# Claude Financial Data Analyst

![hero](public/hero.png)

A Next.js application that combines Claude with interactive data visualization so you can analyze financial data through a chat interface.

## Features

- **Intelligent Data Analysis**: Powered by Claude Haiku 4.5 and Claude Sonnet 5.5
- **Multi-Format File Upload Support**:
  - Text/code files (.txt, .md, .html, .py, .csv, etc.)
  - PDF documents (text-based PDFs only; scanned documents are not supported)
  - Images
- **Interactive Data Visualization**: Depending on the conversation context and the data being analyzed, Claude can generate the following charts:
  - Line charts (time series data and trends)
  - Bar charts (comparisons of a single metric)
  - Multi-bar charts (comparisons of multiple metrics)
  - Area charts (volume or quantity over time)
  - Stacked area charts (component breakdowns)
  - Pie charts (distribution analysis)
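
In the app, Claude decides which chart to draw. As a rough guide to when each type fits, here is a minimal rule-based sketch of the list above. The names `ChartType`, `DataShape`, and `suggestChart`, along with the rules themselves, are hypothetical and are not taken from the app's source.

```typescript
// Hypothetical types for illustration; not the app's actual schema.
type ChartType = "line" | "bar" | "multiBar" | "area" | "stackedArea" | "pie";

interface DataShape {
  overTime: boolean; // the x-axis is a date or period
  seriesCount: number; // number of metrics being plotted
  partsOfWhole: boolean; // the values add up to a meaningful total
  measuresVolume: boolean; // the values are amounts or quantities
}

// Assumed heuristic: map the shape of the data to one of the six chart types.
function suggestChart(shape: DataShape): ChartType {
  if (shape.overTime) {
    // Several components of one total, tracked over time.
    if (shape.partsOfWhole && shape.seriesCount > 1) return "stackedArea";
    return shape.measuresVolume ? "area" : "line";
  }
  // A snapshot of how a total is distributed.
  if (shape.partsOfWhole) return "pie";
  return shape.seriesCount > 1 ? "multiBar" : "bar";
}

// Example: revenue by segment, per quarter.
console.log(
  suggestChart({ overTime: true, seriesCount: 3, partsOfWhole: true, measuresVolume: true })
); // prints "stackedArea"
```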

## Getting Started

### Prerequisites

- Node.js 20 or later (required by `@anthropic-ai/sdk` v1)
- A Claude API key

### Installation

1. Clone the repository:
   ```bash
   git clone https://github.com/anthropics/anthropic-quickstarts.git
   cd anthropic-quickstarts/financial-data-analyst
   ```

2. Install dependencies:
   ```bash
   npm install
   ```

3. Create a `.env.local` file in the project root (the `financial-data-analyst` directory) and replace the placeholder with your API key:
   ```env
   ANTHROPIC_API_KEY=your_api_key_here
   ```

4. Run the development server:
   ```bash
   npm run dev
   ```

Open [http://localhost:3000](http://localhost:3000) in your browser to use the app.
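
If the app does not respond, the Node.js version and the API key are worth checking first. The sketch below tests both requirements; `checkSetup` is a hypothetical helper and is not part of this project.

```typescript
// Hypothetical helper: returns a list of setup problems (empty when all is well).
function checkSetup(
  nodeVersion: string,
  env: Record<string, string | undefined>
): string[] {
  const problems: string[] = [];

  // "v20.11.1" -> 20 (parseInt stops at the first dot).
  const major = Number.parseInt(nodeVersion.replace(/^v/, ""), 10);
  if (Number.isNaN(major) || major < 20) {
    problems.push(`Node.js 20+ is required, found ${nodeVersion}`);
  }

  const key = env["ANTHROPIC_API_KEY"]?.trim();
  if (!key) {
    problems.push("ANTHROPIC_API_KEY is not set");
  } else if (key === "your_api_key_here") {
    // The placeholder was copied into .env.local without being replaced.
    problems.push("ANTHROPIC_API_KEY still holds the placeholder value");
  }

  return problems;
}

// Example with an outdated Node.js version and no key: reports two problems.
console.log(checkSetup("v18.19.0", {}));
```

From Node.js code you would call it as `checkSetup(process.version, process.env)`. Next.js loads `.env.local` for you, but a standalone script does not do so by default.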

## Technology Stack

- **Frontend**:
  - Next.js 14
  - React
  - Tailwind CSS
  - shadcn/ui components
  - Recharts (data visualization)
  - PDF.js (PDF processing)

- **Backend**:
  - Next.js API Routes
  - Edge Runtime
  - Anthropic TypeScript SDK (`@anthropic-ai/sdk` v1.x)
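
To show how these pieces could fit together, here is a minimal sketch of how an API route might turn a chat message and an uploaded file into a Messages API request body. It assumes that text from PDFs has already been extracted (for example with PDF.js) and that images arrive base64-encoded. `Upload`, `buildRequest`, and the `max_tokens` value are hypothetical and may differ from the app's actual route.

```typescript
// Hypothetical upload shape; assumes PDFs were already converted to text.
type Upload =
  | { kind: "text"; name: string; text: string }
  | { kind: "image"; mediaType: string; base64: string };

// Text and base64 image content blocks as used by the Messages API.
type ContentBlock =
  | { type: "text"; text: string }
  | { type: "image"; source: { type: "base64"; media_type: string; data: string } };

// Hypothetical helper: builds the request body for a single user turn.
function buildRequest(model: string, question: string, upload?: Upload) {
  const content: ContentBlock[] = [];

  if (upload?.kind === "image") {
    content.push({
      type: "image",
      source: { type: "base64", media_type: upload.mediaType, data: upload.base64 },
    });
  } else if (upload?.kind === "text") {
    // Inline the file contents so the model can read them as plain text.
    content.push({ type: "text", text: `File ${upload.name}:\n${upload.text}` });
  }

  // The user's question goes after the attached material.
  content.push({ type: "text", text: question });

  return {
    model,
    max_tokens: 1024, // assumed limit, adjust as needed
    messages: [{ role: "user" as const, content }],
  };
}

// "your-model-id" is a placeholder, not a real model name.
const request = buildRequest("your-model-id", "Chart revenue by quarter", {
  kind: "text",
  name: "revenue.csv",
  text: "period,revenue\nQ1,200",
});
console.log(JSON.stringify(request, null, 2));
```

Making the API call inside a server-side route keeps `ANTHROPIC_API_KEY` out of the browser.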

## Usage Examples

The assistant can help with financial analysis tasks such as:

1. **Data Extraction & Analysis**:
   - Upload financial documents
   - Extract key metrics
   - Analyze trends and patterns

2. **Visualization Creation**:
   - Generate charts based on data
   - Customize visualizations
   - Compare multiple metrics

3. **Interactive Analysis**:
   - Ask questions about the data
   - Request specific visualizations
   - Get detailed explanations
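
The path from an uploaded file to a metric to chartable data can be sketched as follows. This assumes a simple two-column CSV with a header row and no quoted fields; `ChartRow`, `toChartRows`, and the sample figures are made up for illustration.

```typescript
// Hypothetical row shape: one object per data point.
interface ChartRow {
  period: string;
  revenue: number;
  growthPct: number | null; // null when there is no usable previous value
}

// Assumes a "period,revenue" header and no quoted commas.
function toChartRows(csv: string): ChartRow[] {
  const rows: ChartRow[] = [];
  let previous: number | null = null;

  for (const line of csv.trim().split(/\r?\n/).slice(1)) {
    const [period, rawRevenue] = line.split(",");
    const revenue = Number(rawRevenue);
    // Period-over-period growth, skipped for the first row or a zero baseline.
    const growthPct: number | null =
      previous === null || previous === 0
        ? null
        : (100 * (revenue - previous)) / previous;
    rows.push({ period, revenue, growthPct });
    previous = revenue;
  }

  return rows;
}

// Made-up sample data: growth comes out as null, 25, and -20.
const chartRows = toChartRows("period,revenue\nQ1,200\nQ2,250\nQ3,200");
console.log(chartRows);
```

Recharts charts take an array of objects like this through their `data` prop, with `dataKey` selecting the field to plot (for example `revenue` or `growthPct`).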

## Interesting Use Cases

Although the assistant is designed primarily for financial analysis, it can be adapted to other domains:

1. **Environmental Data Analysis**:
   - Analyze climate change trends
   - Visualize pollution levels over time
   - Compare renewable energy adoption across regions

2. **Sports Performance Tracking**:
   - Upload athlete performance data
   - Generate visualizations of key metrics
   - Analyze trends and patterns in team statistics

3. **Social Media Analytics**:
   - Process engagement data from various platforms
   - Create charts showing follower growth and interaction rates
   - Analyze sentiment trends in user comments

4. **Educational Progress Tracking**:
   - Upload student performance data
   - Visualize learning progress over time
   - Compare different teaching methods or curriculums

5. **Health and Fitness Monitoring**:
   - Process personal health data from wearables
   - Create charts for metrics like steps, heart rate, and sleep patterns
   - Analyze long-term health trends and provide insights

You can also combine image uploads with charts. For example, upload a picture and ask for a pie chart of what appears most often in it.

![Image Analysis](public/image-analysis.png)
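
The counting step behind such a pie chart might look like the sketch below, assuming the model has already listed one label per object it sees. `Slice`, `toPieSlices`, and the sample labels are hypothetical.

```typescript
// Hypothetical slice shape for a pie chart.
interface Slice {
  name: string;
  value: number;
}

// Counts each label and returns the slices with the most common first.
function toPieSlices(labels: string[]): Slice[] {
  const counts = new Map<string, number>();
  for (const label of labels) {
    counts.set(label, (counts.get(label) ?? 0) + 1);
  }
  return Array.from(counts.entries())
    .map(([name, value]) => ({ name, value }))
    .sort((a, b) => b.value - a.value);
}

// Made-up labels: "car" (3) comes first, then "tree" (2), then "dog" (1).
const slices = toPieSlices(["tree", "car", "car", "dog", "car", "tree"]);
console.log(slices);
```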

